# client-comms/ — per-case communication logs

One folder per case. Inside each, a running `log.md` records every client contact, incoming and outgoing, across phone, email, text, letter, and in-person meetings. The log is created and appended to by `/legal-clinic:client-comms-log`.

## Layout

```
client-comms/
├── _README.md                     # this file
└── [case-id]/
    └── log.md                     # append-only running log
```

## Slug

Name the folder with the same case ID used elsewhere (the intake record, the `case_id` field in `deadlines.yaml`). One case = one folder.
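
A minimal sketch of the case-ID-to-path mapping, assuming IDs contain only letters, digits, hyphens, and underscores. The `log_path` helper, the `CASE_ID_RE` pattern, and the sample ID are hypothetical and not part of `/legal-clinic:client-comms-log`.

```python
import re
from pathlib import Path

# Assumption: IDs start with a letter or digit and otherwise use only
# letters, digits, hyphens, and underscores.
CASE_ID_RE = re.compile(r"[A-Za-z0-9][A-Za-z0-9_-]*")


def log_path(root: Path, case_id: str) -> Path:
    """Hypothetical helper: return root/[case-id]/log.md for a case."""
    # Reject slashes, dots, and spaces so an ID cannot point outside root.
    if not CASE_ID_RE.fullmatch(case_id):
        raise ValueError(f"unexpected case ID: {case_id!r}")
    # Use the ID verbatim so the folder name matches the other records.
    return root / case_id / "log.md"


example = log_path(Path("client-comms"), "case-001")  # hypothetical ID
```

The ID is validated rather than normalized because rewriting it (lowercasing, stripping characters) could map two cases to one folder or break the match with `deadlines.yaml`.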

## Why this exists

- **Malpractice defense:** "we communicated X on date Y" needs a record behind it.
- **Continuity at handoff:** the incoming student can read the log and learn the client's story without re-interviewing.
- **Pattern visibility:** five voicemails unreturned over six weeks is a supervision flag.
- **Client file retention:** law school clinics have retention obligations, and this log is part of the complete file.
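
The voicemail pattern can in principle be read straight from the entry headings described in the next section. Incoming voicemails are logged with the medium `voicemail-received`. The sketch below is one possible reading, assuming the square brackets in the heading template are placeholders and "unreturned" means an incoming voicemail with no later outgoing contact. The function names are hypothetical.

```python
import re
from datetime import datetime, timedelta

# Assumption: headings hold a timestamp, direction, and medium with no
# literal brackets, separated by U+2014 as in the entry template.
HEADING_RE = re.compile(
    r"^## (\d{4}-\d{2}-\d{2} \d{2}:\d{2}) \u2014 (in|out) \u2014 (.+)$",
    re.MULTILINE,
)


def unreturned_voicemails(log_text, now, window=timedelta(weeks=6)):
    """Hypothetical helper: count recent incoming voicemails with no later reply."""
    pending = []
    # Sort by timestamp so the order of entries in the file does not matter.
    for stamp, direction, medium in sorted(HEADING_RE.findall(log_text)):
        if direction == "out":
            # Assumption: any outgoing contact answers all earlier voicemails.
            pending.clear()
        elif medium.strip().lower() == "voicemail-received":
            pending.append(datetime.strptime(stamp, "%Y-%m-%d %H:%M"))
    # Keep only the voicemails that fall inside the look-back window.
    return sum(1 for when in pending if now - when <= window)


def needs_supervision_flag(log_text, now):
    """Hypothetical helper: apply the five-in-six-weeks example threshold."""
    return unreturned_voicemails(log_text, now) >= 5
```

A count like this only surfaces a pattern for a supervisor to look at; it cannot tell whether an outgoing contact actually answered the client's question.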

## What the log entries look like

```markdown
## [YYYY-MM-DD HH:MM] — [in / out] — [medium]

**Who (student):** [name]
**Who (client side):** [client name, or third-party if call from opposing counsel/etc]
**Duration / length:** [10 min call | 3-paragraph email | 2-page letter]

**Summary:**
[What happened, 2-4 sentences. Substance plus tone where it matters.]

**Action items:**
- [Item the student owes the client, with deadline]
- [Item the client owes the student, with expected timing]

**Follow-up due:** [date if applicable]

**Notes:**
[Anything that matters but doesn't fit above — language used, family dynamic observed, client anxiety level]
```
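
A minimal sketch of filling in this template from structured fields, assuming the square brackets are placeholders and that empty optional fields are written as "None". The `Entry` class, its field names, and the sample values are hypothetical, not the command's actual implementation.

```python
from dataclasses import dataclass, field
from datetime import datetime

SEP = " \u2014 "  # heading separator from the template (U+2014)


@dataclass
class Entry:
    """Hypothetical model of one log entry."""
    when: datetime
    direction: str  # "in" or "out"
    medium: str
    student: str
    client_side: str
    length: str
    summary: str
    action_items: list[str] = field(default_factory=list)
    follow_up: str = ""
    notes: str = ""

    def render(self) -> str:
        if self.direction not in ("in", "out"):
            raise ValueError("direction must be 'in' or 'out'")
        stamp = self.when.strftime("%Y-%m-%d %H:%M")
        # Assumption: empty optional fields are written as "None".
        items = [f"- {item}" for item in self.action_items] or ["- None"]
        return "\n".join([
            "## " + SEP.join([stamp, self.direction, self.medium]),
            "",
            f"**Who (student):** {self.student}",
            f"**Who (client side):** {self.client_side}",
            f"**Duration / length:** {self.length}",
            "",
            "**Summary:**",
            self.summary,
            "",
            "**Action items:**",
            *items,
            "",
            f"**Follow-up due:** {self.follow_up or 'None'}",
            "",
            "**Notes:**",
            self.notes or "None",
        ]) + "\n"


# Hypothetical sample values.
sample = Entry(
    datetime(2024, 3, 1, 9, 30), "out", "call", "Student A", "Client B",
    "10 min call", "Confirmed the meeting time. Client sounded relieved.",
    action_items=["Send document checklist by 2024-03-04"],
).render()
```

Writing every field, even when empty, keeps entries uniform and lets a reader tell "no follow-up due" apart from "forgot to record it".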

## What this folder does NOT contain

- Substantive case analysis (that's in the intake / memo / status files)
- Drafts of documents (those are in separate case folders)
- Privileged attorney-only notes (those stay in whatever the clinic uses for internal case notes)

The comms log is a factual record of contact, not legal work product. Keep the substance of each contact in the log; keep strategy and analysis elsewhere.

## Retention

Append-only. Never edit past entries — if something was wrong or needs clarification, add a new entry referencing the old one. The record of what was said and when is part of the client file; rewriting history defeats the purpose.
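
One way to follow this rule in code is to write each new entry above the existing ones (most recent first, as `/legal-clinic:client-comms-log` does), leave earlier text unchanged, and record a correction as a new entry that cites the timestamp of the old one. This is a sketch; both helpers are hypothetical additions.

```python
from pathlib import Path


def append_entry(log: Path, entry: str) -> None:
    """Hypothetical helper: add an entry to the top of the log, most recent first."""
    log.parent.mkdir(parents=True, exist_ok=True)
    # Create the file if needed and keep existing content unchanged below the new entry.
    existing = log.read_text(encoding="utf-8") if log.exists() else ""
    log.write_text(entry.rstrip("\n") + "\n\n" + existing, encoding="utf-8")


def append_correction(log: Path, heading: str, old_stamp: str, text: str) -> None:
    """Hypothetical helper: correct an earlier entry by appending a new one."""
    lines = log.read_text(encoding="utf-8").splitlines()
    # Refuse to cite an entry whose heading is not in the log.
    if not any(line.startswith(f"## {old_stamp}") for line in lines):
        raise ValueError(f"no entry dated {old_stamp}")
    # The new entry references the old one in its summary.
    append_entry(
        log,
        f"{heading}\n\n**Summary:**\nCorrects the entry of {old_stamp}. {text}",
    )
```

These helpers constrain only this code path. Anyone with write access can still edit the file by hand, so the rule ultimately depends on practice and on whatever file history the clinic keeps.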
